# React + TypeScript + Vite

This template provides a minimal setup for running React in Vite, with hot module replacement (HMR) and a basic set of ESLint rules.

Two official Vite plugins for React are currently available:

- [@vitejs/plugin-react](https://github.com/vitejs/vite-plugin-react/blob/main/packages/plugin-react) uses [Babel](https://babeljs.io/) for Fast Refresh
- [@vitejs/plugin-react-swc](https://github.com/vitejs/vite-plugin-react/blob/main/packages/plugin-react-swc) uses [SWC](https://swc.rs/) for Fast Refresh
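
As a minimal sketch of how one of these plugins can be enabled, the config below registers it in Vite's `plugins` array. It assumes a `vite.config.ts` file at the project root and that the chosen plugin is already installed; your generated config may contain more options.

```ts
// vite.config.ts (assumed file name and location: project root)
import { defineConfig } from 'vite'
// Babel-based plugin; change the specifier to '@vitejs/plugin-react-swc' to use SWC instead
import react from '@vitejs/plugin-react'

export default defineConfig({
  // Registers the React plugin, which provides Fast Refresh during development
  plugins: [react()],
})
```

Both packages export a plugin factory as their default export, so with default options switching between them should only require changing the import. Use one plugin or the other, not both.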

## Expanding the ESLint configuration

If you are developing a production application, we recommend enabling type-aware lint rules, which use TypeScript's type information to catch problems that syntax-only rules cannot detect:

```js
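// eslint.config.js
import { globalIgnores } from 'eslint/config'
import tseslint from 'typescript-eslint'

export default tseslint.config([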
  globalIgnores(['dist']),
  {
    files: ['**/*.{ts,tsx}'],
    extends: [
      // Other configs...

      // Remove tseslint.configs.recommended and replace with this
      ...tseslint.configs.recommendedTypeChecked,
      // Alternatively, use this for stricter rules
      ...tseslint.configs.strictTypeChecked,
      // Optionally, add this for stylistic rules
      ...tseslint.configs.stylisticTypeChecked,

      // Other configs...
    ],
    languageOptions: {
      parserOptions: {
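        // TSConfig files that supply type information to the linter
        project: ['./tsconfig.node.json', './tsconfig.app.json'],
        // Base directory for the paths above (import.meta.dirname requires Node.js 20.11+)
        tsconfigRootDir: import.meta.dirname,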
      },
      // other options...
    },
  },
])
```
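
To illustrate what type-aware rules add, here is a small sketch of code that compiles but leaks an `any` value, next to a version that narrows it first. The names `User`, `isUser`, `readNameUnsafe`, and `readName` are hypothetical, and the rule names in the comments come from the `recommendedTypeChecked` preset.

```ts
// Hypothetical shape, used only for this example
interface User {
  name: string
}

// Compiles, but JSON.parse returns `any`, so the result is never checked
function readNameUnsafe(json: string): string {
  const data = JSON.parse(json) // expected report: no-unsafe-assignment
  return data.name // expected reports: no-unsafe-member-access, no-unsafe-return
}

// Type guard: true only for a non-null object whose `name` is a string
function isUser(value: unknown): value is User {
  return (
    typeof value === 'object' &&
    value !== null &&
    typeof (value as { name?: unknown }).name === 'string'
  )
}

// Treats the parsed value as `unknown` and validates it before use
function readName(json: string): string {
  const data: unknown = JSON.parse(json)
  if (!isUser(data)) {
    throw new Error('expected an object with a string "name"')
  }
  return data.name
}

console.log(readNameUnsafe('{"name":42}')) // prints 42: a number, despite the string return type
console.log(readName('{"name":"Ada"}')) // prints Ada
```

Nothing in the syntax of `readNameUnsafe` reveals the problem; the linter needs the return type of `JSON.parse`, which is why `parserOptions.project` must point at the TSConfig files.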

You can also install [eslint-plugin-react-x](https://github.com/Rel1cx/eslint-react/tree/main/packages/plugins/eslint-plugin-react-x) and [eslint-plugin-react-dom](https://github.com/Rel1cx/eslint-react/tree/main/packages/plugins/eslint-plugin-react-dom) for React-specific lint rules:

```js
// eslint.config.js
import { globalIgnores } from 'eslint/config'
import reactX from 'eslint-plugin-react-x'
import reactDom from 'eslint-plugin-react-dom'
import tseslint from 'typescript-eslint'

export default tseslint.config([
  globalIgnores(['dist']),
  {
    files: ['**/*.{ts,tsx}'],
    extends: [
      // Other configs...
      // Enable lint rules for React
      reactX.configs['recommended-typescript'],
      // Enable lint rules for React DOM
      reactDom.configs.recommended,
    ],
    languageOptions: {
      parserOptions: {
        project: ['./tsconfig.node.json', './tsconfig.app.json'],
        tsconfigRootDir: import.meta.dirname,
      },
      // other options...
    },
  },
])
```
